# Dispatch has been retired
Source: https://claude.com/docs/cowork/guide/dispatch

Dispatch was a limited beta feature that let you message Claude from your phone and have it work on your computer. Dispatch has been retired.

Your Dispatch memory and chats don't move unless you choose to move them. To learn how to keep them and where to work next, see [What happened to Dispatch in Claude Cowork](https://support.claude.com/en/articles/13947068).