# Network access for shell commands
Source: https://claude.com/docs/cowork/guide/network-access

Which hosts the shell commands in a Cowork task can reach, and what works on package registries and GitHub.

When a Cowork task runs on your computer, Claude runs its shell commands in a virtual machine (VM). Your network settings decide which hosts those commands can reach. Some of those hosts are download-only in a task.

Some computers can't run a VM. If your organization deploys Claude Desktop with its own model provider, Claude still runs tasks on such a computer, without shell commands.

## What a task can reach

On individual plans, the settings are in **Settings > Capabilities**. When **Use the internet while making files** is on, click **Manage** next to **Allowed websites** to set **Which sites to allow**. On the Free plan, **Use the internet while making files** appears without **Allowed websites**. On Team and Enterprise plans, your admin configures them for the whole organization in **Organization settings > Capabilities**, where they use the names in the second column of the following table.

| In Settings | In Organization settings | Shell commands can reach |
| - | - | - |
| **Use the internet while making files** is off | **Allow network egress** is off | `anthropic.com` and `claude.com` hosts |
| **Which sites to allow** is **None** | **Domain allowlist** is **None** | Those hosts, plus the domains under **Add a website** or **Additional allowed domains** |
| **Which sites to allow** is **Standard download sites only** | **Domain allowlist** is **Package managers only** | The same, plus common package registries and `github.com` |
| **Which sites to allow** is **Any website** | **Domain allowlist** is **All domains** | Any host, unless your organization applied the [HIPAA configuration](/docs/cowork/hipaa-setup#limit-network-access-for-cowork-shell-commands) |
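
To see which row of the table applies to a task, you could ask Claude to probe a few hosts from the VM. This is a minimal sketch that assumes `curl` is installed in the VM. The function name `probe` is hypothetical.

```shell
# probe (hypothetical name): print each host and the HTTP status it returns.
# Assumption: curl is available in the VM.
probe() {
  for host in "$@"; do
    # -s: no progress output, -o /dev/null: discard the body, -m 10: give up after 10 seconds.
    # curl reports status 000 when it gets no HTTP response.
    code=$(curl -s -o /dev/null -m 10 -w '%{http_code}' "https://$host/" || true)
    printf '%s %s\n' "$host" "$code"
  done
}

# Example (example.com stands in for a host that isn't on any allowlist):
#   probe claude.com registry.npmjs.org github.com example.com
```

How a blocked host shows up can vary, so compare each result with the one for `claude.com`, which every setting allows.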

## Connectors and MCP servers

The network settings on this page don't apply to connectors, desktop extensions, or local Model Context Protocol (MCP) servers. Entering a service's domain in **Add a website** or **Additional allowed domains** doesn't change what any of them can reach. Claude Desktop handles connector requests outside the VM and usually sends them through Anthropic's servers, which contact the service. Desktop extensions and local MCP servers run on your computer, outside the VM, and use your computer's network connection.

MCP servers that a plugin adds, including its connectors, might be an exception. They're usually outside the VM too. In some setups, such as when your organization turns on the `requireCoworkFullVmSandbox` managed setting, Claude might start them in the VM or contact them from the VM. The network settings then apply to that traffic, and a host that isn't allowed is blocked.

On Team and Enterprise plans, your admin manages connectors and desktop extensions in **Organization settings > Connectors**.

If your organization deploys Claude Desktop with its own model provider, Claude Desktop contacts each connector's service directly from your computer and ignores `requireCoworkFullVmSandbox`. For the controls in that case, see [MCP, plugins, skills, and hooks](/docs/third-party/claude-desktop/extensions).

## Download-only hosts

If a task can reach the hosts in the following table, it can download from them, but uploads to them are blocked. The upload block doesn't apply when **Which sites to allow** is **Any website**, or when your organization's **Domain allowlist** is **All domains**. To publish or push, [use a terminal on your own computer](#push-or-publish-from-your-own-computer).

| Host | Works | Blocked |
| - | - | - |
| `registry.npmjs.org`, `registry.yarnpkg.com`, `crates.io` | Package installs and `npm audit` | Publishing, unpublishing, and account changes |
| `github.com` | `git clone`, `git fetch`, and `git pull` over HTTPS | `git push`, other uploads, Git LFS, and SSH remotes (`git@github.com:`) |

If your organization deploys Claude Desktop with its own model provider, your admin's [list of allowed hosts](/docs/third-party/claude-desktop/web-tools#web-fetch) replaces the network settings on this page. In that case, Claude Desktop doesn't block uploads to the hosts in the table.

These limits aren't a security boundary. Don't rely on them alone to keep data inside the VM.
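
Before you start a task, it can help to check whether a repository relies on Git LFS or an SSH remote, since both are blocked for `github.com`. This rough sketch assumes that `.git` is a regular directory and that any LFS rules are in the top-level `.gitattributes`. The function name `check_repo` is hypothetical.

```shell
# check_repo (hypothetical name): warn about GitHub features that are blocked in a task.
# Assumptions: .git is a directory, and LFS rules live in the top-level .gitattributes.
check_repo() {
  dir=$1
  # Files tracked by Git LFS carry the filter=lfs attribute.
  if grep -qs 'filter=lfs' "$dir/.gitattributes"; then
    echo "uses Git LFS"
  fi
  # Match both the scp-style and the ssh:// form of a GitHub remote URL.
  if grep -Eqs 'url = (git@github\.com:|ssh://git@github\.com/)' "$dir/.git/config"; then
    echo "has an SSH remote"
  fi
}

# Example:
#   check_repo .
```

No output means neither pattern was found in those two files.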

## What a blocked command shows

A blocked command fails, and its output usually says why. A blocked `git push` prints this line:

```text theme={null}
remote: Cowork blocked this request: only git clone, git fetch and plain downloads from GitHub work here, not git push, other uploads or Git LFS. To push or upload, use a terminal on your own computer.
```

A blocked publish command gets the message below. npm shows only the short form, `403 Package registry is download-only`.

```text theme={null}
Package registries are download-only inside Cowork: publishing, unpublishing and account changes are blocked. Run those commands in a terminal on your own computer.
```

Two errors don't say why the command failed. Git LFS reports an `Authorization error`. With an SSH remote, `git` reports a closed connection for both fetch and push. To clone or fetch a repository that has an SSH remote, use its `https://github.com/` URL instead.
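
One way to get that URL is to swap the SSH prefix for the HTTPS one. This is a minimal sketch. The function name `to_https` is hypothetical, and `OWNER/REPO` is a placeholder.

```shell
# to_https (hypothetical name): rewrite a GitHub SSH URL as an HTTPS URL.
# URLs that don't start with a GitHub SSH prefix are printed unchanged.
to_https() {
  printf '%s\n' "$1" |
    sed -E 's#^(git@github\.com:|ssh://git@github\.com/)#https://github.com/#'
}

# OWNER/REPO is a placeholder.
to_https git@github.com:OWNER/REPO.git   # prints https://github.com/OWNER/REPO.git

# Example: fetch over HTTPS without changing the saved origin remote.
#   git fetch "$(to_https "$(git remote get-url origin)")"
```

Passing the URL to `git fetch` leaves your SSH remote in place, so pushing from your own computer keeps working as before.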

## Servers with outdated encryption

Starting January 4, 2027, shell commands might not connect to servers that support only finite field Diffie-Hellman key exchange or DSA keys. PostgreSQL clients, such as `psql`, might connect to those servers without encryption instead of failing. To prevent that, set `sslmode=require` or a stricter value, such as `verify-ca` or `verify-full`.
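
The default `sslmode` for `psql` is `prefer`, which allows an unencrypted connection. One way to rule that out is the `PGSSLMODE` environment variable, as in this minimal sketch. The function name `psql_tls` and the host, user, and database names are hypothetical.

```shell
# psql_tls (hypothetical name): run psql so that it refuses unencrypted connections.
# PGSSLMODE sets the default sslmode for this one psql invocation.
psql_tls() {
  PGSSLMODE=require psql "$@"
}

# Example (hypothetical host, user, and database); \conninfo reports the connection's SSL status:
#   psql_tls -h db.example.com -U app -d appdb -c '\conninfo'
```

With `require`, a server that can't negotiate encryption produces a connection error. An `sslmode` in the connection string takes precedence over `PGSSLMODE`.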

For repositories on Azure DevOps or AWS CodeCommit, use `https://` URLs in tasks instead of SSH remotes. For other servers, see how to check and update [SSH and SFTP servers](/docs/third-party/claude-desktop/older-servers#check-an-ssh-or-sftp-server) and [HTTPS servers](/docs/third-party/claude-desktop/older-servers#check-an-https-server). Before you restart an SSH server, run `sshd -t` to validate its configuration, because the server won't start with settings that it doesn't support.
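
On the server, you could tie the restart to that check so a bad configuration never triggers one. This sketch assumes an OpenSSH server managed by systemd and an account with `sudo`. The function name `restart_sshd` is hypothetical, and the service name varies by distribution.

```shell
# restart_sshd (hypothetical name): restart the SSH server only if its configuration is valid.
# Assumptions: OpenSSH, systemd, and sudo access.
restart_sshd() {
  service=${1:-sshd}   # Assumption: often "sshd", but "ssh" on Debian and Ubuntu.
  # sshd -t exits with a nonzero status when the configuration is invalid.
  if sudo sshd -t; then
    sudo systemctl restart "$service"
  else
    echo "sshd -t failed, not restarting $service" >&2
    return 1
  fi
}

# Example:
#   restart_sshd ssh
```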

## Push or publish from your own computer

Ask Claude to make the changes in a folder you connected to the task. Then open a terminal on your own computer and go to that folder. Review the changes, then commit and push them, or run the publish command yourself.
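
For a Git repository, those steps might look like this minimal sketch. It assumes the current branch already has an upstream to push to. The function name `review_and_push`, the folder path, and the commit message are hypothetical.

```shell
# review_and_push (hypothetical name): show the changes, then commit and push after you confirm.
# Assumption: the current branch already tracks an upstream branch.
# The parentheses run the body in a subshell, so your terminal's directory doesn't change.
review_and_push() (
  cd "$1" || exit 1
  git status --short         # Lists modified and untracked files.
  git --no-pager diff HEAD   # Shows changes to tracked files only.
  printf 'Commit and push these changes? [y/N] '
  read -r answer
  [ "$answer" = y ] || exit 1
  git add -A && git commit -m "$2" && git push
)

# Example (hypothetical folder and message):
#   review_and_push ~/projects/my-app "Apply changes from Cowork task"
```

The diff doesn't include untracked files, so open any new files that `git status` lists before you confirm.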

## Related

These pages cover related topics.

* [Organize work with projects](/docs/cowork/guide/projects) for the folders a task can read and write
* [Install plugins](/docs/cowork/guide/plugins) for what a plugin can add to Cowork
* [Cowork overview](/docs/cowork/overview) for an introduction to Cowork