# Install plugins
Source: https://claude.com/docs/cowork/guide/plugins

Add packaged skills, connectors, and agents to Cowork from the plugin marketplace or a file.

A plugin is a package that extends what Claude can do in Cowork. Installing one can add skills, MCP connectors, subagents, commands, or hooks in a single step. Plugins come from the marketplace, from your organization, or from a file you upload.

A plugin you install is saved to your account, so its skills and connectors are also available in chat and in Claude Code. [Plugins](/docs/plugins/overview) covers what each surface loads; this page covers the Cowork side.

To get started, [install a plugin](#install-a-plugin) from **Customize**, or [add a Git repository as a marketplace](#use-a-git-repository-as-a-marketplace) to share plugins without publishing them.

## What a plugin can contain

A plugin can contain any combination of the following components.

| Component | What it adds |
| - | - |
| Skills | Reusable instructions that teach Claude a workflow |
| Connectors | MCP servers that give Claude access to an external service |
| Agents | Specialized subagents Claude can delegate to |
| Hooks | Scripts that run at defined points in a session |

After installing, open the plugin to see what it provides. Skills and agents appear as tabs; connectors and hooks have their own pages.
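
If you have a plugin as a folder, you can check which components it includes before you install it. The following is a minimal sketch. The paths in `COMPONENT_PATHS` are an assumption borrowed from the Claude Code plugin layout, and `list_components` is a hypothetical helper, so adjust both to match your plugin.

```python
import tempfile
from pathlib import Path

# Assumption: these locations follow the Claude Code plugin layout.
COMPONENT_PATHS = {
    "Skills": "skills",
    "Connectors": ".mcp.json",
    "Agents": "agents",
    "Hooks": "hooks/hooks.json",
}


def list_components(plugin_dir):
    """Hypothetical helper: return the components whose assumed path exists."""
    root = Path(plugin_dir)
    return [name for name, rel in COMPONENT_PATHS.items() if (root / rel).exists()]


# Build a throwaway plugin folder with a skills directory and a connector file.
with tempfile.TemporaryDirectory() as tmp:
    (Path(tmp) / "skills").mkdir()
    (Path(tmp) / ".mcp.json").write_text("{}")
    found = list_components(tmp)

print(found)  # ['Skills', 'Connectors']
```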

## Install a plugin

You browse, install, and upload plugins from the **Plugins** page. Open **Customize** in the sidebar, then select **Plugins**.

**1. Browse the marketplace**

Select **Discover** to see available plugins. The default marketplace is
Anthropic's official catalog; you can add other marketplaces by URL.

**2. Install**

Select a plugin and click **Install**. Installing doesn't add any connectors
or sign you in to them. If the plugin includes connectors, open its
**Connectors** tab afterward to add or connect each one.

**3. Review components**

Open the installed plugin to see its skills, connectors, agents, and hooks.
Select **Disable plugin** to turn the whole plugin off, or use the
**Connectors** tab to connect or disconnect each connector individually.

To install from a file instead, select the upload option on the **Plugins** page and choose the plugin package.

## Use a Git repository as a marketplace

A Git repository that contains plugin packages can serve as a marketplace, which lets you share plugins without publishing them to the public catalog. A marketplace you add yourself can be a repository on GitHub (including GitHub Enterprise) or a public repository on GitLab or Bitbucket. To distribute plugins to everyone in a Team or Enterprise organization, an Owner syncs the repository from organization settings instead, as [Manage plugins for your organization](/docs/plugins/admin#add-your-own-plugins) describes.

**1. Add the repository**

On the Plugins page, select **Add marketplace** and enter the repository's
URL. Cowork accepts the standard `https://github.com/owner/repo` form and
the `owner/repo` shorthand for GitHub.

**2. Install plugins from it**

Plugins defined in the repository appear alongside plugins from other
marketplaces. Install them the same way.
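
The following sketch shows how the two accepted URL forms in step 1 relate to each other. It isn't Cowork's parser: `to_marketplace_url` is a hypothetical helper, and the characters allowed in the shorthand pattern are an assumption.

```python
import re

# Assumption: a simplified pattern for the owner/repo shorthand.
SHORTHAND = re.compile(r"[\w-]+/[\w.-]+")


def to_marketplace_url(value):
    """Hypothetical helper: expand owner/repo to a GitHub URL, keep full URLs."""
    value = value.strip()
    if value.startswith("https://"):
        return value  # Already a full URL, so pass it through unchanged.
    if SHORTHAND.fullmatch(value):
        return f"https://github.com/{value}"
    raise ValueError(f"Expected a URL or owner/repo, got: {value!r}")


print(to_marketplace_url("owner/repo"))  # https://github.com/owner/repo
```

The shorthand doesn't name a host, so a repository on GitLab or Bitbucket likely needs its full URL.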

Select **Check for updates** on a marketplace to pull the latest plugins from its repository, or turn on **Sync automatically**.

For marketplaces your organization manages, see [Manage plugins for your organization](/docs/plugins/admin), or [MCP, plugins, skills, and hooks](/docs/cowork/3p/extensions) if your organization deploys Claude Desktop with its own model provider.

## Limits

The following are the default limits for plugin packages and marketplaces.

| Limit | Value |
| - | - |
| Plugin package size (uncompressed) | 200 MB |
| Files per plugin package | 20,000 |
| Marketplace repository archive | 512 MB |
| Marketplaces you can add | 25 |
| Plugins per marketplace you add | 1,000 |
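
You can check a plugin folder against the two package limits before you upload it. The following is a minimal sketch: `check_package` is a hypothetical helper, and it assumes 1 MB means 1,000,000 bytes, the stricter of the two common readings.

```python
import tempfile
from pathlib import Path

MB = 1_000_000  # Assumption: decimal megabytes.


def check_package(plugin_dir, max_bytes=200 * MB, max_files=20_000):
    """Hypothetical helper: return a message for each limit the folder exceeds."""
    files = [p for p in Path(plugin_dir).rglob("*") if p.is_file()]
    total = sum(p.stat().st_size for p in files)  # Uncompressed size on disk.
    problems = []
    if total > max_bytes:
        problems.append(f"size {total} bytes exceeds {max_bytes}")
    if len(files) > max_files:
        problems.append(f"{len(files)} files exceeds {max_files}")
    return problems


with tempfile.TemporaryDirectory() as tmp:
    for name in ("a.md", "b.md"):
        (Path(tmp) / name).write_text("hello")
    within_limits = check_package(tmp)
    # Lower the file limit to show what a failure looks like.
    over_limit = check_package(tmp, max_files=1)

print(within_limits)  # []
print(over_limit)  # ['2 files exceeds 1']
```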

Don't use symbolic links in a plugin or skill that you upload, because they're either refused or left out of the upload. Include the files they point to instead.
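
One way to replace links with real files is to copy the plugin to a staging folder and pack the copy. In the following sketch, `stage_without_symlinks` and the folder names are hypothetical.

```python
import shutil
import tempfile
from pathlib import Path


def stage_without_symlinks(plugin_dir, staging_dir):
    """Hypothetical helper: make a copy of the plugin with links resolved."""
    # symlinks=False copies what each link points to, not the link itself.
    return Path(shutil.copytree(plugin_dir, staging_dir, symlinks=False))


with tempfile.TemporaryDirectory() as tmp:
    work = Path(tmp)
    (work / "shared").mkdir()
    (work / "shared" / "notes.md").write_text("shared notes")
    plugin = work / "my-plugin"
    plugin.mkdir()
    # The plugin links to a folder that lives outside it.
    (plugin / "shared").symlink_to(work / "shared", target_is_directory=True)

    staging = stage_without_symlinks(plugin, work / "staging")
    still_linked = (staging / "shared").is_symlink()
    staged = (staging / "shared" / "notes.md").read_text()

print(still_linked)  # False
print(staged)  # shared notes
```

Resolved links add to the package's size and file count, so compare the staged copy, not the original folder, against the limits.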

The in-app skill viewer previews individual files up to 1 MB. Larger files appear in the file list as "too large to preview" but are still available to Claude at runtime.
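
To see in advance which files the viewer probably won't preview, you can list the ones over the limit. In this sketch, `too_large_to_preview` is a hypothetical helper, and 1 MB is assumed to mean 1,000,000 bytes.

```python
import tempfile
from pathlib import Path

PREVIEW_LIMIT = 1_000_000  # Assumption: 1 MB in decimal bytes.


def too_large_to_preview(skill_dir):
    """Hypothetical helper: return relative paths of files over the limit."""
    root = Path(skill_dir)
    return sorted(
        p.relative_to(root).as_posix()
        for p in root.rglob("*")
        if p.is_file() and p.stat().st_size > PREVIEW_LIMIT
    )


with tempfile.TemporaryDirectory() as tmp:
    (Path(tmp) / "small.md").write_text("short")
    (Path(tmp) / "large.bin").write_bytes(b"\0" * (PREVIEW_LIMIT + 1))
    large_files = too_large_to_preview(tmp)

print(large_files)  # ['large.bin']
```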

## Plugins managed by your organization

On Team and Enterprise plans, administrators can require certain plugins for everyone in the organization. Required plugins install automatically and show **This plugin is required by your organization**; you can't remove them.

For how administrators provision plugins, see [Manage plugins for your organization](/docs/plugins/admin).

## Update and remove plugins

Cowork checks each plugin's source marketplace for updates. If you've edited a plugin's files locally, Cowork detects the change and warns you before an update overwrites your edits.
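
To know which files you changed before you accept an update, you can compare file hashes against a snapshot taken earlier. This is a sketch of one common technique, not necessarily how Cowork detects edits; `snapshot`, `changed_files`, and the choice of SHA-256 are assumptions.

```python
import hashlib
import tempfile
from pathlib import Path


def snapshot(plugin_dir):
    """Hypothetical helper: map each relative path to its SHA-256 digest."""
    root = Path(plugin_dir)
    return {
        p.relative_to(root).as_posix(): hashlib.sha256(p.read_bytes()).hexdigest()
        for p in root.rglob("*")
        if p.is_file()
    }


def changed_files(before, after):
    """Hypothetical helper: list paths that were added, removed, or edited."""
    paths = before.keys() | after.keys()
    return sorted(path for path in paths if before.get(path) != after.get(path))


with tempfile.TemporaryDirectory() as tmp:
    (Path(tmp) / "a.md").write_text("original")
    (Path(tmp) / "b.md").write_text("original")
    installed = snapshot(tmp)  # Taken right after installing.
    (Path(tmp) / "a.md").write_text("edited")
    edits = changed_files(installed, snapshot(tmp))

print(edits)  # ['a.md']
```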

If your organization deploys Claude Desktop with its own model provider, replacing or editing a plugin that you uploaded keeps the previous version, up to 20 versions. The plugin's **Files** tab lists them, and **Roll back** puts one back in use. Removing the plugin also removes its versions.

To remove a plugin you installed, open it under **Customize > Plugins** and select **Remove**. You can't remove a plugin marked **This plugin is required by your organization**.

## Next steps

* [Plugins](/docs/plugins/overview): how plugins work across Claude products
* [Manage plugins for your organization](/docs/plugins/admin): administrator provisioning on Team and Enterprise plans
* [Submit a plugin](/docs/plugins/submit): publish your own to the marketplace
* [MCP, plugins, skills, and hooks](/docs/third-party/claude-desktop/extensions): for organizations that deploy Claude Desktop with their own model provider