# Organize work with projects
Source: https://claude.com/docs/cowork/guide/projects

Group folders, instructions, and context into a Cowork project so Claude starts each session with the right setup.

A Cowork project collects everything Claude needs for a recurring area of work: the local folders to read and write, standing instructions, useful links, and a dedicated memory store. When you start a session inside a project, Claude is already set up with that context.

Projects live on your computer. They aren't synced to the cloud or shared with other people.

## What a project holds

Each project bundles the following, and you can change any of it after creation.

| Item | Purpose |
| - | - |
| Description | What the project is for |
| Folders | One or more local folders Claude can read and write inside this project's sessions |
| Instructions | Standing guidance applied to every session in the project |
| Links | Reference URLs (documents, dashboards, repositories) Claude can consult |
| Projects from Chat | Projects you made in Chat (claude.ai) whose knowledge this Cowork project can draw on |
| Memory | A project-scoped memory store that persists across sessions |

## Create a project

Open **Projects** in the left navigation and choose the **+** button to start. You're offered three starting points.

**1. Choose a starting point**

Select one of these options:

* **Start from scratch** to create an empty project with a new folder
* **Import a project** to bring an existing claude.ai project into Cowork
* **Use an existing folder** to point at a folder you already work from

**2. Name and describe it**

Give the project a name and a short description so you can tell it apart in
the sidebar.

**3. Add folders and instructions**

Attach the local folders Claude should have access to, and write any
standing instructions you want applied to every session.

You can attach more folders, links, or projects from Chat at any time from the project's settings.

If your organization deploys Claude Desktop with its own model provider, it can add ready-made projects to your list. Your copy is yours to change, archive, or delete, and a deleted one doesn't come back. Changes that your organization makes later reach your copy only while you haven't changed its name, description, or instructions.

If a project that you import has the same name as one of yours, you can choose **Merge into existing**. The imported project's sessions then move into your project, and its description, if it has one, goes below yours. A ready-made project from your organization keeps its own description.
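
The update rule can be sketched in a few lines of Python. This is an illustration, not Claude Desktop's code: `Project` and the function are hypothetical.

```python
from dataclasses import dataclass


@dataclass
class Project:
    """Hypothetical model of a project, for illustration only."""
    name: str
    description: str
    instructions: str


def receives_org_changes(copy: Project, delivered: Project) -> bool:
    """True while name, description, and instructions are all unchanged."""
    return (copy.name, copy.description, copy.instructions) == (
        delivered.name,
        delivered.description,
        delivered.instructions,
    )
```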

## Work inside a project

Select a project in the sidebar to start a new Cowork session with that project's folders mounted and instructions applied. Files Claude creates land in the project's folders; what Claude learns during the session is saved to the project's memory for next time.

If your organization deploys Claude Desktop with its own model provider, a project remembers the model that you pick in it. Tasks that you start on the project's page use that model, and your other tasks and chats keep theirs.

If your organization deploys Claude Desktop with its own model provider, Claude can read two more kinds of memory. In a project, it can read what it remembers about you. In your chats and tasks outside projects, it can read your projects' memory. This sharing is on for every project, including the projects you already have, until you turn it off. It's read-only: Claude can't change either memory from the other side.

In these organizations, Claude saves what you tell it rather than its own findings. It's told to save private details, such as your health, your pay, or a card number, only when you ask it to. It also updates a private detail that it already has when you tell it that the detail has changed. If you ask Claude to forget something, it can permanently delete the memory that holds it. In a project, it can delete only from that project's memory.

To keep a project's memory apart, open **Memory** on the project's page and turn off **Use account memory**. If your organization has turned on the project coordinator, the switch is in the project's settings, under **Memory**.
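
One way to read the memory rules is as a small access table, sketched here with the hypothetical function `memory_access`. It covers what Claude can do inside a project.

```python
def memory_access(store: str, sharing_on: bool) -> set[str]:
    """Hypothetical helper: what Claude can do with a memory store in a project.

    `store` is "project" or "account". `sharing_on` stands for the
    project's Use account memory switch.
    """
    if store == "project":
        return {"read", "save", "delete"}
    # The other store is read-only.
    return {"read"} if sharing_on else set()


print(memory_access(store="account", sharing_on=True))  # {'read'}
```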

If your organization deploys Claude Desktop with its own model provider, Claude can link to your earlier chats. In a chat or task on your computer, ask for a link to a chat that Claude found, and select the link to open that chat.

If your organization deploys Claude Desktop with its own model provider and has turned on the project coordinator, you can comment on a page of a PDF, Word document, or PowerPoint presentation that Claude made in a thread. Open the file, click the page where you want a change, and describe the change. A Word document opens as text, so select **Layout** first to comment on a page.

In these organizations, type `/diff` in the thread to see what Claude changed in the project's folders. When Claude adds to or changes the index of the project's memory there, the thread says **Updated project memory**. Select it to see what changed.

When you have opened a web page from the project's **Files** or from Claude's message and Claude changes it, the new version shows automatically. If you have clicked in the page, it stays as it is, since it may hold something you typed, and the file may be marked **Out of date**. Once Claude is done or is waiting for your answer, the new version shows after you click or type in the message box. If you typed something in the page, the old version stays instead, with what you typed. In both cases, you can choose **Reload** at any time to see the new version, but what you did in the page is then lost.
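
The conditions for when an open web page updates are easier to follow in order. The function `shows_new_version` and its parameters are hypothetical names for those conditions, and the order of the checks is an assumption based on the description.

```python
def shows_new_version(
    clicked_in_page: bool,
    typed_in_page: bool,
    claude_idle: bool,  # done, or waiting for your answer
    used_message_box: bool,  # clicked or typed in the message box
    chose_reload: bool = False,
) -> bool:
    """Hypothetical helper. Assumption: checks apply in this order."""
    if chose_reload:
        return True  # what you did in the page is lost
    if typed_in_page:
        return False  # the old version stays, with what you typed
    if not clicked_in_page:
        return True  # an untouched page updates automatically
    return claude_idle and used_message_box
```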

If your organization deploys Claude Desktop with its own model provider and hasn't turned on the project coordinator, **Files** in a project on your computer shows the pages of Word, Excel, and PowerPoint files once Claude's workspace is set up there.

If your organization deploys Claude Desktop with its own model provider, a chat in a project can read the files in the project's folders. To view a file that Claude read, select it, and it opens beside the chat. If your organization has turned on the project coordinator, Claude can also search the web, open web pages, and use your organization's connectors in the project's own chat, under the same settings as in a task. The project's list of scheduled tasks shows whether a one-time task's run failed, is still running, or is waiting for you. With the project coordinator, it shows the same for the last run of a repeating task that is on.

In the same organizations, a task on your computer that you start from **New** with a project selected can use the project's files and its folders on your computer. It doesn't get these folders:

* A folder on a network drive (on a Mac, on any other disk)
* A folder that is reached through a symbolic link
* A folder that came with an import or that you added in an older version of Claude Desktop, until you add it again
* A folder that doesn't respond within a second or two

The app tells Claude which folders are missing, unless your first message is a command such as `/compact`. The task gets only one folder and the project's files if a link or another app has opened **New** at that project folder since you started Claude, if a link supplied words of your message, or if the folder is one that you have to add again. If two projects share a first folder, the task gets only that folder, and Claude isn't told. To use another folder, add it to the task, or start the task from the project's page.

If you remove a folder from the project, scheduled tasks that Claude has set up in the project stop using it too, unless it was the first folder of the task. In that case, the scheduled task goes on using it. In these organizations, a task that you move into a project can use the files you added to the project, but not the folders you connected to it. It keeps that access if you move it out again.
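
For the ordinary case, a task started from **New** with a project selected, the folder exclusions amount to a filter. In this minimal sketch, `Folder`, its flags, and `split_folders` are hypothetical, and the cases where the task gets a single folder are left out.

```python
from dataclasses import dataclass


@dataclass
class Folder:
    """Hypothetical description of one project folder."""
    path: str
    network_drive: bool = False
    other_disk: bool = False
    via_symlink: bool = False
    must_add_again: bool = False  # imported, or added in an older version
    responds: bool = True  # answers within a second or two


def split_folders(folders: list[Folder], on_mac: bool) -> tuple[list[str], list[str]]:
    """Return (folders the task gets, folders reported as missing)."""
    usable, missing = [], []
    for folder in folders:
        excluded = (
            folder.network_drive
            or (on_mac and folder.other_disk)
            or folder.via_symlink
            or folder.must_add_again
            or not folder.responds
        )
        (missing if excluded else usable).append(folder.path)
    return usable, missing
```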

If your organization deploys Claude Desktop with its own model provider and has set up the GitHub connector, a project can have files from a GitHub repository. On the project's page, add files, choose **GitHub**, and pick a repository, a branch, and the files. Claude Desktop copies the text files among them to your computer. The copies don't update by themselves: choose **Sync now** to get the newest version. If you or Claude changed a copy, it stays in the project as a separate file, and **Sync now** puts the repository's version beside it. If your organization has turned on the project coordinator, projects have neither **GitHub** nor **Sync now**.

If you disconnect GitHub, your organization turns it off, or your GitHub account can no longer open the repository, the copies are removed the next time you open the project's page or Claude starts work in the project. They come back once Claude can open the repository with your account again. If Claude Desktop can't reach GitHub, or its sign-in there has ended, the copies stay.

If you export your work, or if your organization changes the organization ID that it sets for the app, the copies come along. In the new place they're ordinary files, and Claude Desktop doesn't ask GitHub about them. To get newer versions there, add the repository again. The newer versions appear beside the earlier copies.

If your work is imported to your organization's server, the copies that nobody has changed go there as ordinary files. Without an import, they stay on your computer, and Claude Desktop doesn't tell you. A repository's copies also stay on your computer if not all of them fit, if you've shared the project there, or if Claude Desktop signs in to the server with a shared key and not as you. In those cases, Claude Desktop names the repository. If your organization's server offers the repository under **GitHub** in projects, add it there. Otherwise, upload the files you need. If you add a repository on the server whose copies already went there, delete those copies from the project, because **Sync now** doesn't update them.
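
The effect of **Sync now** on changed and unchanged copies can be modeled as follows. `Copy` and `sync_now` are hypothetical. The sketch assumes that every selected file still exists in the repository, and it doesn't model how the two side-by-side files are named.

```python
from dataclasses import dataclass


@dataclass
class Copy:
    """Hypothetical local copy of one repository file."""
    path: str
    text: str
    changed: bool = False  # edited by you or by Claude


def sync_now(
    copies: list[Copy], repository: dict[str, str]
) -> tuple[dict[str, str], dict[str, str]]:
    """Return (synced copies, changed copies kept as separate files)."""
    # Assumption: every copied path still exists in the repository.
    synced = {copy.path: repository[copy.path] for copy in copies}
    # A changed copy is kept beside the repository's version.
    kept = {copy.path: copy.text for copy in copies if copy.changed}
    return synced, kept
```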

A project folder that is reached through a symbolic link isn't mounted when two things are true: the link sits inside another of the project's folders, or inside a folder that a Cowork task on your task list uses, and the link leads outside that folder. The session starts without the linked folder, and the app tells you. Replace it in the project with the actual folder you want.
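
To check a folder against this rule yourself, you can look for a link on its path that escapes the folder it sits in. The helper `escapes_through_link` is hypothetical and may differ from the app's own check. It assumes Python 3.9 or later.

```python
import os
from pathlib import Path


def escapes_through_link(folder: Path, other_folders: list[Path]) -> bool:
    """Hypothetical check, not the app's own.

    `other_folders` holds the project's other folders and the folders
    that tasks on your task list use.
    """
    folder = Path(os.path.abspath(folder))  # absolute, links not resolved
    roots = [root.resolve() for root in other_folders]
    for part in (folder, *folder.parents):
        if not part.is_symlink():
            continue
        location = part.parent.resolve() / part.name  # where the link sits
        target = part.resolve()  # where the link leads
        for root in roots:
            if location.is_relative_to(root) and not target.is_relative_to(root):
                return True
    return False
```

When the check returns `True`, `folder.resolve()` gives the actual folder to add instead.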

Cowork can't read or change certain protected folders, even when they are inside a connected folder. Examples are `~/.ssh` and some folders that other apps start programs from. You can't add a protected folder to a session either.

You can't make hard links in a folder connected to a Cowork session, so `ln` without `-s`, `cp -l`, and `git clone --local` fail there. Copy the file instead, and clone without `--local`. `cp -a`, `rsync -H`, and `mv` from outside the folder report an error when the source folder holds hard-linked files, and the copy keeps only one name for each hard-linked file. Extracting an archive that holds hard links does the same. Use `cp -r`, or `rsync` without `-H`, instead.
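
If you aren't sure whether a folder holds hard links, a short script can list them and make a copy that has none. Both function names are hypothetical. The sketch relies on the file's link count (`st_nlink`) and on `shutil.copytree`, which, like `cp -r`, writes a separate file for each name.

```python
import shutil
from pathlib import Path


def hard_linked_files(folder: Path) -> list[Path]:
    """Hypothetical helper: regular files that have more than one name."""
    return sorted(
        path
        for path in folder.rglob("*")
        if path.is_file() and not path.is_symlink() and path.stat().st_nlink > 1
    )


def copy_without_hard_links(source: Path, destination: Path) -> None:
    """Hypothetical helper: copy a folder, one independent file per name."""
    # symlinks=True recreates symbolic links instead of following them.
    shutil.copytree(source, destination, symlinks=True)
```

Each name becomes its own file, so the copy can take more disk space than the original.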

When you drag files or folders into a project, individual files are copied into the project's first folder, and folders are mounted as additional project folders. A file or folder that is already inside one of the project's folders stays where it is and isn't copied or mounted.

A copied file never replaces a file that is already in the first folder. If that folder already has a file with the same name, the copy is saved with a number added to its name, such as `notes (1).txt` for `notes.txt`. If the original name and every numbered name up to `notes (19).txt` are already taken, the file isn't copied. If some files or folders can't be added, the app names up to three and counts the rest. If any of them is a `\\server\share` path, none are added. Claude reads individual files up to 50 MB.
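
A minimal sketch of the naming rule for dragged files, using the hypothetical function `copy_name`.

```python
from pathlib import PurePath
from typing import Optional


def copy_name(name: str, taken: set[str]) -> Optional[str]:
    """Hypothetical helper: name for the copy, or None if it isn't copied."""
    if name not in taken:
        return name
    path = PurePath(name)
    # Numbered names go up to (19).
    for number in range(1, 20):
        candidate = f"{path.stem} ({number}){path.suffix}"
        if candidate not in taken:
            return candidate
    return None


print(copy_name("notes.txt", {"notes.txt"}))  # notes (1).txt
```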

Cowork asks for your permission each time you open a Microsoft Office or OpenDocument file that can contain macros, such as a `.docm`, `.xls`, or `.odt` file. For other files, Cowork asks at most once per task, the first time you open the file in another app.
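
The difference between the two kinds of prompt can be sketched with a hypothetical `PromptTracker` class. It lists only the three example extensions, not the full set, and it assumes that "once per task" is counted per file.

```python
from pathlib import PurePath

# Only the examples named in the text, not the full list.
MACRO_CAPABLE = {".docm", ".xls", ".odt"}


class PromptTracker:
    """Hypothetical per-task record of files already opened."""

    def __init__(self) -> None:
        self.opened: set[str] = set()

    def may_ask(self, file_name: str) -> bool:
        """True if opening this file can show a permission prompt."""
        if PurePath(file_name).suffix.lower() in MACRO_CAPABLE:
            return True  # asks every time
        # Assumption: "once per task" is tracked for each file.
        first_time = file_name not in self.opened
        self.opened.add(file_name)
        return first_time
```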

## Add folders and files from Google Drive

If your organization deploys Claude Desktop with its own model provider, has turned on the project coordinator, and has set up the Google Drive connector, you can add folders and files from Google Drive to a project on your computer. Open **Context** on the project's page, select **+**, and choose **Add a Google Drive folder** or **Add a Google Drive file**. You can also add a folder when you create the project. The project keeps a link to each, not a copy, and Claude opens them with Google Drive.

## Let Claude ask and change settings

If your organization deploys Claude Desktop with its own model provider and has turned on the project coordinator, Claude can put a choice to you as a card in the project. Select an option to answer, or reply in the chat. The first answer counts. Work that doesn't depend on your answer goes on meanwhile.

You can also ask Claude in the project's chat to change the project's instructions or the model that new threads start with. Open threads that follow that model switch too. Claude doesn't pick a model that Claude Desktop knows can't run Auto mode, such as Claude Haiku 4.5. While this chat is in Auto mode, it doesn't pick one that Claude Desktop can't recognize either. You can pick any model in the project's settings. Unless Auto mode is on, Claude shows you each change and saves it once you allow it.

In a thread, you can ask Claude to use another model for that thread. Claude doesn't switch to a model that Claude Desktop knows can't run Auto mode, such as Claude Haiku 4.5. While the thread is in Auto mode, it doesn't switch to a model that Claude Desktop can't recognize either. You can pick any model in the thread yourself.
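
The project's chat and a thread appear to follow the same rule for which models Claude picks. The sketch below states it once with the hypothetical function `claude_may_pick`, where `None` stands for a model that Claude Desktop can't recognize.

```python
from typing import Optional


def claude_may_pick(runs_auto_mode: Optional[bool], auto_mode_on: bool) -> bool:
    """Hypothetical helper. Applies only to Claude's choice, not yours.

    `runs_auto_mode` is True or False for a model that Claude Desktop
    knows, and None for one that it can't recognize.
    """
    if runs_auto_mode is None:
        return not auto_mode_on  # ruled out only while Auto mode is on
    return runs_auto_mode  # a model known not to run Auto mode is never picked
```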

When a thread asks you something in its reply, you can answer in the project's chat, and Claude passes your answer on. If Claude has nothing to add, a line below your answer shows which thread is working on it. If you edit a message that Claude has already answered and the edit doesn't change the meaning, such as a typo fix, Claude might not reply again. If the message started a thread that is now resolved and whose work was stopped before it was done, your edit waits and goes to the thread with the next message there.

When Claude drafts a message for you on a card, select **Not now** to put the draft aside. With your next message, Claude is told not to send the draft unless you ask it to.

If Claude stops replying in the project's chat, open the project's settings, choose **Advanced**, and then choose **Restart** next to **Restart Claude**. Claude begins a new conversation and sees which steps it had already taken, so that it doesn't repeat them.

When a thread makes or changes a document that lives elsewhere, such as a Google Doc, you get a card with a link to it. The document is also listed under **Context**.

After a thread reports back, Claude in the project's chat can continue by itself: it starts the next thread or writes to an existing one. It doesn't ask you first, unless your organization has turned off Auto mode. Each thread asks you about its own steps according to its permission mode.

If your organization has set up the GitHub connector, a thread follows the pull requests that it opened. When a reviewer comments, a check fails, or the pull request is merged or closed, Claude continues the work in that thread while Claude Desktop is open. It can push changes without asking you first if the thread's permission mode allows it.

To follow a pull request only when you ask, open **Settings**, choose **Claude Code**, and turn off **Auto-fix pull requests**. If you've never used that switch, it can show as off while threads still follow their pull requests. In that case, turn it on and then off again. If your organization is set up for HIPAA, threads follow pull requests only once you've turned the switch on, or when you ask. If your organization has turned off the Code tab, there's no such switch, but you can ask Claude in the thread to stop. Pull requests that a thread already follows stay followed until you ask Claude to stop.

After you press **Stop** in a thread, news about its pull requests waits until you or the project's chat writes in that thread again. **Stop** in the project's chat does the same for each thread that began with a message of yours. After you delete a message in a thread, news waits until you write a message there yourself.
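
The switch effectively has three states: on, off, and never used. This sketch shows how they might decide whether a thread follows a pull request it just opened. The function `follows_new_pull_request` is hypothetical, and it assumes that the GitHub connector is set up.

```python
from typing import Optional


def follows_new_pull_request(
    switch: Optional[bool], hipaa: bool, you_asked: bool = False
) -> bool:
    """Hypothetical helper. Assumption: the GitHub connector is set up.

    `switch` is the Auto-fix pull requests setting, or None if you have
    never used it (it can still show as off).
    """
    if you_asked:
        return True
    if switch is None:
        return not hipaa  # HIPAA organizations must turn it on first
    return switch
```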

When you reach a spend limit that your organization set in its Claude apps gateway, a card in the chat says so, and a notice above the message box lets you ask for more.

When a thread's work is done, Claude marks the thread as resolved. You can reopen it from its menu, and it reopens automatically when there is something new in it.

When a thread needs your approval, its card in the project says what Claude wants to do, and you can answer there. A few requests open the task first, because only the task's own card shows everything that you would allow. An example is a request for an artifact that can use your connectors without asking.

## Delete a thread

If your organization deploys Claude Desktop with its own model provider and has turned on the project coordinator, a project has threads. When you delete a thread from its menu in the project, the files that Claude made in it stay with the project, in a folder named after the thread. A file that is already there with the same content isn't added twice, and any other file whose name is taken gets a number, such as `costs 2.xlsx`. If the project can't keep the files, for example because one can't be read, the app asks you again before it deletes them with the thread. Some files, such as hidden ones, are renamed in the project, and links to other files are left out. If that happened, the app tells you after the delete. If one of the thread's files is open in another program, the delete can fail after the files were kept, and then you don't get that notice.

When you delete a thread from anywhere else, such as **Recents**, the files that Claude saved outside your folders are deleted with it. The app warns you before it deletes them. **Free up space** in Settings also deletes threads. In most cases, it first keeps their files with the project, and it leaves a thread alone if its files can't be kept at that moment. It doesn't tell you if some files were left out. While the project coordinator is off or can't run, for example because your organization has turned projects off, **Free up space** deletes the files with the thread, so copy the files you need first.
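
What happens to a thread's files depends on where you delete it from. This summary sketch uses hypothetical names for the function, its parameters, and the three places, and it ignores the exceptions implied by "in most cases".

```python
def files_after_delete(
    deleted_from: str, can_keep: bool = True, coordinator_runs: bool = True
) -> str:
    """Hypothetical helper: the usual outcome for a thread's files.

    `deleted_from` is "project_menu", "free_up_space", or "elsewhere".
    """
    if deleted_from == "project_menu":
        return "kept" if can_keep else "app asks again"
    if deleted_from == "free_up_space":
        if not coordinator_runs:
            return "deleted"
        return "kept" if can_keep else "thread left alone"
    # Anywhere else, such as Recents.
    return "deleted after a warning"
```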

## Start from Claude's suggestions

If your organization deploys Claude Desktop with its own model provider and has turned on the project coordinator, Claude writes the first message in your first project's chat, unless you write before it does. If the project has a goal, files from your computer, or a linked folder, Claude reads the files and then suggests up to four pieces of work or asks what it needs to know. If the project still has only a name a few seconds later, Claude asks what you'd like to start with. To start a thread on a suggestion, select it. Claude doesn't start any of them by itself. In any project, you can also ask Claude to suggest what to start.

## Pause a project

If your organization deploys Claude Desktop with its own model provider and has turned on the project coordinator, you can pause a project. Open the project's settings, choose **Advanced**, and then choose **Pause project**. Claude stops its work in the project, and the project's scheduled tasks and reminders wait.

When you choose **Resume**, a one-time task whose time passed more than a day ago is turned off instead of running late. A reminder that Claude set in a thread still comes, but late. A message that you sent from the project's page goes to Claude when you choose **Resume**. The project tells you about any other message that Claude didn't get, so that you can send it again. Until you send it again, delete it, or write something else, reminders that Claude had already set for itself in that thread wait. A reminder that you asked for waits a day. If Claude in the project's chat was writing to a thread just as you paused the project, Claude learns after **Resume** that its message didn't arrive and can send it again.
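
The one-day cutoff for one-time tasks can be written as a date comparison. The function `task_on_resume` is hypothetical.

```python
from datetime import datetime, timedelta


def task_on_resume(due: datetime, resumed: datetime) -> str:
    """Hypothetical helper: what happens to a one-time task on Resume."""
    if due > resumed:
        return "still scheduled"
    if resumed - due > timedelta(days=1):
        return "turned off"
    return "runs late"


print(task_on_resume(datetime(2026, 3, 1, 9), datetime(2026, 3, 3, 9)))  # turned off
```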

## Get a reminder in the same conversation

If your organization deploys Claude Desktop with its own model provider, you can ask Claude in a task or in a project's thread to remind you of something or to check something later, such as "Remind me at 3 PM to call Dana." At that time, Claude continues in the same conversation. Claude can also set a reminder for itself there, for example to check whether a download has finished. If your organization has turned on the project coordinator, you can also set a reminder from a thread's menu. Claude then reminds you in the project's chat, and its message appears in a box.

A reminder in a task on your computer comes only while Claude Desktop is open. If the app is closed when a reminder is due, the reminder comes after you open the app again. If Claude is waiting for you in that conversation when a reminder is due, for example for an answer to its question, the reminder waits until you respond to Claude there. If you asked for the reminder yourself, Claude Desktop shows a notification. If you archive the task or thread before you respond, Claude Desktop turns the reminder off. While your organization has scheduled tasks turned off, the only reminders that come are the ones you set from a thread's menu.
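
These conditions can be read as a set of checks at the moment a reminder is due. The function `due_reminder` and its parameters are hypothetical.

```python
def due_reminder(
    app_open: bool = True,
    claude_waiting: bool = False,
    archived: bool = False,
    scheduled_tasks_off: bool = False,
    from_thread_menu: bool = False,
) -> str:
    """Hypothetical helper."""
    if scheduled_tasks_off and not from_thread_menu:
        return "doesn't come"
    if not app_open:
        return "waits for the app to open"
    if claude_waiting:
        # Archiving before you respond turns the reminder off.
        return "turned off" if archived else "waits for your response"
    return "comes now"
```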

A reminder stays with its task on your computer. An export of your work doesn't include it, and it doesn't come along if your organization moves your work to its own server. Claude Desktop then names the reminders that you asked for, in a notice after the move or on the last screen of an import or export, so that you can ask Claude to set them again. If the app copies your tasks because your organization's ID changed, a reminder in a copy waits until you've sent a message there.

## Cowork projects and claude.ai projects

A Cowork project is not the same thing as a project on claude.ai. They're stored separately and have different capabilities.

| | Cowork project | claude.ai project |
| - | - | - |
| Lives | On your computer only | In your Claude account |
| Holds local folders | Yes | No |
| Shareable with teammates | No | Yes, on Team and Enterprise |

You can link a claude.ai project into a Cowork project so Cowork sessions can draw on its knowledge. Linking doesn't merge them; the claude.ai project stays where it is.

## Archive a project

Archiving removes the project from your list and deletes its metadata (name, instructions, links, memory). It does not touch the local folders you attached; your files stay exactly where they are on disk.

To archive, open the project's menu in the sidebar and choose **Archive**.

If your organization deploys Claude Desktop with its own model provider, archiving keeps the project's name, instructions, links, and memory. To bring the project back, open the **Archived** tab on the Projects page and choose **Unarchive**. If your organization has turned on the project coordinator, you can read the chats and tasks of an archived project, but not continue them until you unarchive it. This also applies to projects that you archived in an earlier version.

## How long a project's chats and tasks stay

If your organization deploys Claude Desktop with its own model provider, it can set a period after which Claude Desktop deletes old chats and tasks. A project's chats and tasks stay until nobody has used the project for that long. Claude Desktop then deletes them, together with the files that Claude saved in them outside your folders. It keeps the project with its other files, instructions, and memory.

Artifacts that Claude made in a task stay, and so do a chat's artifacts that you used within that time. A chat's artifacts stay up to 30 days longer while a scheduled task's run is overdue or still going, or when the last run of a scheduled task that is on failed or started without one of its folders. This doesn't apply to a task in a paused project.

A scheduled task that is on also keeps the project's chats and tasks, unless your organization has turned off scheduled tasks. A reminder that is still to come in one of the project's tasks or threads keeps them too. The scheduled task's own past runs are deleted one by one, by their age, unless the project coordinator is on and can run on your computer.
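
The main retention decision, leaving out artifacts and past runs, can be sketched as one check. The function `chats_are_deleted` is hypothetical, and the 90-day period in the example is made up.

```python
from datetime import date, timedelta


def chats_are_deleted(
    last_used: date,
    today: date,
    period: timedelta,
    scheduled_task_on: bool = False,
    scheduled_tasks_allowed: bool = True,
    reminder_pending: bool = False,
) -> bool:
    """Hypothetical helper for a project's chats and tasks."""
    if scheduled_task_on and scheduled_tasks_allowed:
        return False
    if reminder_pending:
        return False
    return today - last_used >= period


# The 90-day period is a made-up example value.
print(chats_are_deleted(date(2026, 1, 1), date(2026, 6, 1), timedelta(days=90)))  # True
```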

## Change the storage folder

When you change the storage folder in Settings, Claude Desktop copies your files to the folder you choose. The old folder keeps its files, and projects with a folder there keep using it, so don't delete it while you need them.

If the folder you choose already has a different file with the same name, Claude Desktop moves that file to a subfolder whose name starts with `Replaced files`. Check that subfolder for edits you want to keep before you delete it. Versions released before December 17, 2026 may overwrite the file instead, so choose an empty folder with those versions.
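
To see which files might be moved or overwritten before you switch folders, you can compare the two folders first. The helper `conflicting_files` is hypothetical and only reads files.

```python
import filecmp
from pathlib import Path


def conflicting_files(current: Path, chosen: Path) -> list[Path]:
    """Hypothetical helper: same relative path, different content."""
    conflicts = []
    for source in sorted(current.rglob("*")):
        if not source.is_file():
            continue
        relative = source.relative_to(current)
        existing = chosen / relative
        # shallow=False compares contents instead of trusting size and time.
        if existing.is_file() and not filecmp.cmp(source, existing, shallow=False):
            conflicts.append(relative)
    return conflicts
```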

## Related

* [Install plugins](/docs/cowork/guide/plugins) to extend what Claude can do in a project's sessions
* [Cowork overview](/docs/cowork/overview) for how projects relate to sessions