# Keep a folder connected after it's renamed or moved
Source: https://claude.com/docs/cowork/guide/renamed-folders

On macOS, Claude Desktop can find a connected folder at its new location and ask whether to keep it connected to your session.

When you connect a folder on your computer to a session that runs in the cloud, Claude reaches the folder by its location. If the folder is renamed or moved, Claude no longer finds it there. On a Mac with macOS 14 or later, Claude Desktop can find the folder at its new location and ask whether to keep it connected, so you don't have to connect it again. For cloud sessions that Anthropic hosts, the prompt is available in Claude Desktop 6.6395.0 or later. If your organization hosts sessions on its own servers, the prompt needs a newer version of Claude Desktop than that.
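
To see why a stored location stops working while the folder can still be recognized, here's a minimal sketch. It assumes a local file system that keeps a folder's device and inode numbers when the folder is renamed on the same volume. The device and inode comparison is only an illustration, not necessarily how Claude Desktop finds the folder, and the function and folder names are hypothetical.

```python
import os
import tempfile


def folder_identity(path: str) -> tuple[int, int]:
    """Return the (device, inode) pair the file system reports for a path.

    Assumption: this pair stands in for "the same folder" in this sketch only.
    """
    info = os.stat(path)
    return info.st_dev, info.st_ino


def rename_demo() -> tuple[bool, bool]:
    """Rename a folder, then report (old path exists, identity unchanged)."""
    with tempfile.TemporaryDirectory() as root:
        # Hypothetical folder names, created on the same volume.
        old_path = os.path.join(root, "reports")
        new_path = os.path.join(root, "reports-final")
        os.mkdir(old_path)

        before = folder_identity(old_path)
        os.rename(old_path, new_path)

        # The old path no longer resolves, but the folder can still be matched.
        return os.path.exists(old_path), folder_identity(new_path) == before


old_path_exists, same_folder = rename_demo()
print("old location exists:", old_path_exists)
print("same folder at new location:", same_folder)
```

A folder on another volume reports a different device number, so this comparison wouldn't match after a move between volumes.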

## Answer the prompt

The prompt appears in Claude Desktop the next time Claude runs a shell command in a session that uses the folder. If your organization hosts sessions on its own servers, the prompt appears instead when Claude can't list, read, or save files in the folder. The prompt shows the folder's new location first, then its old location. Check both before you answer.

* **Keep connected**: in the session that tried to use the folder, Claude can read and modify files at the new location and run commands that access it. Permission to delete files doesn't carry over. Other sessions that use the folder aren't changed, and each one prompts you separately.
* **Not now**: the session that tried to use the folder won't use it until you connect it again. Claude Desktop can ask again after you restart the app.

Claude can rename and move folders inside the folders you connect, so the new location isn't always one you chose. If you didn't rename or move the folder yourself, and didn't ask Claude to, click **Not now**.

You answer by clicking a button. Pressing Return does nothing, and pressing Escape is the same as clicking **Not now**. If you don't answer within 10 minutes, the prompt closes and the session continues without the folder.
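
The ways to answer and their effects can be sketched as a small model. It's a minimal sketch of the rules on this page, not Claude Desktop's code: the `Session` class, the function names, the event and permission labels, and the paths are all hypothetical.

```python
from dataclasses import dataclass, field
from typing import Optional

TIMEOUT_SECONDS = 10 * 60  # The prompt closes after 10 minutes.


@dataclass
class Session:
    """Hypothetical record of the folder one session uses."""
    folder: Optional[str]
    permissions: set[str] = field(default_factory=set)


def resolve_answer(event: str, elapsed_seconds: float) -> Optional[str]:
    """Map a hypothetical input event to an answer, or None if still open."""
    if elapsed_seconds >= TIMEOUT_SECONDS:
        return "timed_out"
    if event == "click_keep_connected":
        return "keep_connected"
    if event in ("click_not_now", "escape"):
        return "not_now"
    return None  # Return, or any other input, leaves the prompt open.


def apply_answer(session: Session, answer: Optional[str], new_location: str) -> None:
    """Update only the session that tried to use the folder."""
    if answer == "keep_connected":
        session.folder = new_location
        # "delete" is left out because that permission doesn't carry over.
        session.permissions = {"read", "modify", "run_commands"}
    elif answer is not None:
        # Not now and a timeout both leave the session without the folder.
        session.folder = None
        session.permissions = set()


# Two sessions use the same folder (hypothetical paths).
granted = {"read", "modify", "run_commands", "delete"}
first = Session("/Users/me/reports", set(granted))
second = Session("/Users/me/reports", set(granted))

answer = resolve_answer("click_keep_connected", elapsed_seconds=30)
apply_answer(first, answer, "/Users/me/reports-final")
print(first.folder)   # /Users/me/reports-final
print(second.folder)  # /Users/me/reports
```

Only `first` changes, and it loses the delete permission. `second` still points at the old location until it gets its own answer.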

If the Claude Desktop window is minimized or another folder prompt is open, the prompt doesn't appear. Claude Desktop tries again the next time Claude needs the folder, once at least a minute has passed.

## When Claude Desktop doesn't ask

Claude Desktop asks only when it can tell that the folder is the same one and can show both locations in full. In the following cases, it doesn't ask and Claude can't reach the folder:

* You use Windows, Linux, or macOS 13 or earlier.
* You last connected the folder with a version of Claude Desktop that doesn't have this prompt, even if you've updated since.
* The folder moved to another drive or volume or to the Trash, or its drive is disconnected.
* The folder is on a network drive, or on a drive that isn't in a Mac format.
* You connected the folder through a symbolic link, or moved it into a protected folder or one your organization doesn't allow.
* Claude is running a scheduled task, or your organization deploys Claude Desktop with its own model provider and doesn't host sessions on its own servers.
* The folder's old or new location is very long, or contains symbols, emoji, or many spaces.

To use the folder again, connect it to the session from its new location.
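
The cases in this section can be sketched as a checklist that returns every reason the prompt wouldn't appear. It's a minimal sketch, not Claude Desktop's logic: `FolderMove`, its fields, and `reasons_not_asked` are hypothetical. This page gives no limits for length, symbols, or spaces, so `locations_displayable` is a value you supply.

```python
from dataclasses import dataclass


@dataclass
class FolderMove:
    """Hypothetical description of a move; the defaults allow the prompt."""
    os_name: str = "macOS"
    os_major_version: int = 14
    last_connected_with_prompt_support: bool = True
    same_volume: bool = True
    in_trash: bool = False
    drive_connected: bool = True
    network_drive: bool = False
    mac_format: bool = True
    connected_via_symlink: bool = False
    protected_or_disallowed_destination: bool = False
    scheduled_task: bool = False
    own_model_provider: bool = False
    self_hosted_sessions: bool = False
    locations_displayable: bool = True  # Assumption: supplied by the caller.


def reasons_not_asked(move: FolderMove) -> list[str]:
    """Return one label for each case that applies to this move."""
    checks = [
        (move.os_name != "macOS" or move.os_major_version < 14,
         "operating system"),
        (not move.last_connected_with_prompt_support,
         "version used to connect"),
        (not move.same_volume or move.in_trash or not move.drive_connected,
         "where the folder went"),
        (move.network_drive or not move.mac_format,
         "drive type"),
        (move.connected_via_symlink or move.protected_or_disallowed_destination,
         "link or restricted folder"),
        # An own model provider blocks the prompt only without self-hosted sessions.
        (move.scheduled_task
         or (move.own_model_provider and not move.self_hosted_sessions),
         "task or deployment"),
        (not move.locations_displayable,
         "location can't be shown in full"),
    ]
    return [label for applies, label in checks if applies]


print(reasons_not_asked(FolderMove()))               # []
print(reasons_not_asked(FolderMove(in_trash=True)))  # ['where the folder went']
```

A single reason is enough to prevent the prompt, so any non-empty result means connecting the folder again from its new location.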

## Related

These pages cover related topics.

* [Organize work with projects](/docs/cowork/guide/projects) for the folders a task can read and write
* [Cowork overview](/docs/cowork/overview) for an introduction to Cowork