# Answer when Claude asks to fetch a web page
Source: https://claude.com/docs/cowork/guide/web-links

Which links Claude fetches without asking in a Cowork task that runs on your computer, and when it asks you first.

In a Cowork task that runs on your computer, Claude can fetch a web page to read it. Claude fetches some links without asking. Before it fetches any other link, it shows a prompt that asks for your approval. This page describes the latest version of Claude Desktop. Earlier versions and tasks that run in the cloud can behave differently, and not every account has this prompt.

## Links that Claude fetches without asking

In **Manual** mode, Claude fetches these links without asking:

* **Links you type or paste**: links in the message box when you send your message, up to 100 in each message.
* **Links in a scheduled task's prompt**: the links in the task's own instructions. Claude can write or change this prompt for you, so check its links each time it does.
* **Links in a message from your phone or the web**: all the links in the text of a message that you send from another device to a task on this computer.
* **Links on a page that Claude fetched**: only links to the same site as the address that Claude fetched. If that address redirected to another site, none of the page's links qualify.
* **Web search results**: in some tasks, the pages that Claude's own web search found.

In **Skip all approvals** mode, Claude fetches any link without asking. In **Auto** mode, an automatic check reviews each fetch and can block it or ask you. If you leave either of these modes during a task, Claude might ask about links that it could fetch before, including links you typed.
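
The three modes can be summarized as one decision. This sketch only models the behavior on this page. The names `Mode`, `next_step`, and `no_prompt_links` are hypothetical, and the automatic check is left as a label because this page doesn't describe how it decides.

```python
from enum import Enum


class Mode(Enum):
    """Hypothetical names for the three approval modes."""

    MANUAL = "Manual"
    AUTO = "Auto"
    SKIP_ALL = "Skip all approvals"


def next_step(mode: Mode, url: str, no_prompt_links: set[str]) -> str:
    """Hypothetical helper: what happens before Claude fetches `url`."""
    if mode is Mode.SKIP_ALL:
        # Any link is fetched without asking.
        return "fetch"
    if mode is Mode.AUTO:
        # The check reviews each fetch and can block it or ask you.
        return "automatic check"
    # Manual mode. Assumption: `no_prompt_links` holds the links that
    # Claude fetches without asking, such as links you typed or pasted.
    return "fetch" if url in no_prompt_links else "ask"
```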

## Links that Claude asks about

Claude asks before it fetches a link that reached the task in any other way. For example, in messages that you send on this computer, Claude asks about these links:

* A link that is only in a connected document whose text is part of your message.
* A link that is only in a quote, a comment, or page data added to your message.
* A link that is only in a message that failed to send, if you send it again with **Retry**.
* A link in a message whose text an app or a web address put in the message box, even if you edited the text before you sent it.

The prompt shows the address in full. Check it before you answer, because an address can carry information from your task to the site, for example in the part after a `?`. If the site redirects Claude to another site, Claude doesn't ask again. The prompt has these buttons:

* **Allow once**: Claude fetches this link.
* **Allow all for this website**: Claude fetches this link and later links to the same host name in this task, until Claude Desktop restarts. A subdomain counts as a different website. Some prompts don't have this button.
* **Deny**: Claude doesn't fetch this link and continues without the page.
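
The following sketch shows how the three answers differ, and why a subdomain still gets a prompt after **Allow all for this website**. It's a model, not Claude Desktop's code: the class and the choice names are hypothetical.

```python
from urllib.parse import urlsplit


class TaskApprovals:
    """Hypothetical record of one task's "allow_all" answers, lost on restart."""

    def __init__(self) -> None:
        self.allowed_hosts: set[str] = set()

    def covered_by_allow_all(self, url: str) -> bool:
        # Host names must match exactly, so a subdomain is a different website.
        return urlsplit(url).hostname in self.allowed_hosts

    def answer(self, url: str, choice: str) -> bool:
        """Record an answer and return True if this link is fetched."""
        if choice == "allow_all":
            self.allowed_hosts.add(urlsplit(url).hostname or "")
            return True
        return choice == "allow_once"
```

In this model, after you allow all for `example.com`, a later link to `example.com` needs no prompt, but a link to `docs.example.com` still does.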

## When Claude can't ask

When a scheduled task starts on its schedule, Claude can't ask you, even if you're at your computer. Unless the task runs in **Skip all approvals** mode, Claude skips any link that it would need to ask about and continues without the page. To let a scheduled task fetch a page, add the page's full address to the task's prompt. Claude can ask in a run that you start with **Run now**, and in any run after you reply in it.
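
These cases can be sketched as a short decision for a link that would normally need a prompt. The function and parameter names are hypothetical, and the sketch assumes that the link isn't in the task's prompt.

```python
def scheduled_run_outcome(
    skip_all_approvals: bool, started_with_run_now: bool, user_replied: bool
) -> str:
    """Hypothetical helper for a link that would normally need a prompt."""
    # Assumption: the link isn't in the task's prompt.
    if skip_all_approvals:
        return "fetch"
    # Claude can ask after Run now, or once you reply in the run.
    if started_with_run_now or user_replied:
        return "ask"
    # Started on its schedule with no reply yet, so Claude can't ask.
    return "continue without the page"
```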

## Organization settings

In some organizations, web fetch isn't available, and Claude fetches no links. An admin can also require a prompt before each fetch. In that case, **Allow all for this website** might cover only the current link.

If your organization deploys Claude Desktop with its own model provider, the sections above don't apply. Your admin's [list of allowed hosts](/docs/third-party/claude-desktop/web-tools#web-fetch) decides which pages Claude can fetch. Your admin can instead set up a connector that fetches pages for Claude. That connector, not the list of allowed hosts, then decides which pages Claude can fetch.
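
A minimal sketch of that order of precedence follows. The names are hypothetical, and the connector and the list of allowed hosts are each reduced to a yes-or-no function, because this page doesn't describe how entries in the list are matched.

```python
from typing import Callable, Optional


def can_fetch(
    url: str,
    list_allows: Callable[[str], bool],
    connector_allows: Optional[Callable[[str], bool]] = None,
) -> bool:
    """Hypothetical helper for deployments with their own model provider."""
    if connector_allows is not None:
        # With a connector, the list of allowed hosts isn't consulted.
        return connector_allows(url)
    return list_allows(url)
```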

## Open links in an HTML file that Claude wrote

This section is about links that you click yourself, in the preview of an HTML file. It also applies if your organization deploys Claude Desktop with its own model provider.

When you click a link to a website, Claude Desktop opens the website in your browser. For some links, Claude Desktop shows the full address and asks you first, for example if the address is very long or leads to a Claude page. Select **Open link** to open the website, or **Cancel** to stay in the file.

If the file is in a folder on your computer, a link does nothing when its address doesn't appear in the text of the file. This happens, for example, when a script in the file builds the address as you click.
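
To illustrate the difference, this sketch compares two links that lead to the same address. The HTML snippets and the function name are hypothetical.

```python
ADDRESS = "https://example.com/report"

# The full address is written in the file.
STATIC_PAGE = '<a href="https://example.com/report">Report</a>'

# A script joins two pieces on click, so the full address is never in the file.
SCRIPTED_PAGE = """<a href="#" onclick="this.href = 'https://example.com/' + 'report'">Report</a>"""


def address_in_file(file_text: str, address: str) -> bool:
    """Hypothetical helper: does the file's text contain the address?"""
    return address in file_text
```

The text of `STATIC_PAGE` contains the address and the text of `SCRIPTED_PAGE` doesn't, so clicking the link in `SCRIPTED_PAGE` would do nothing.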

## Related

These pages cover related topics.

* [Network access for shell commands](/docs/cowork/guide/network-access) for the hosts that a task's shell commands can reach
* [Cowork overview](/docs/cowork/overview) for an introduction to Cowork